# Changelog

## [1.1.2](https://github.com/anthropics/anthropic-sdk-csharp/compare/Vertex-v1.1.1...Vertex-v1.1.2) (2026-12-22)

### Bug Fixes

* **vertex:** keep a custom `BaseUrl` in clients created with `WithOptions`

## [1.1.1](https://github.com/anthropics/anthropic-sdk-csharp/compare/Vertex-v1.1.0...Vertex-v1.1.1) (2026-12-21)

### Bug Fixes

* **vertex:** name the unsupported endpoint in the error message

## [1.1.0](https://github.com/anthropics/anthropic-sdk-csharp/compare/Vertex-v1.0.7...Vertex-v1.1.0) (2026-12-18)

### Features

* **vertex:** support token counting on the Vertex AI client

## [1.0.7](https://github.com/anthropics/anthropic-sdk-csharp/compare/Vertex-v1.0.6...Vertex-v1.0.7) (2026-12-10)

### Bug Fixes

* **deps:** require System.Text.Json 10.0.16

  This version fixes CVE-2026-128145. An app that pins System.Text.Json, System.Text.Encodings.Web or System.IO.Pipelines below 10.0.16 gets build error NU1605 until it raises the pin. On .NET Framework, this also applies to Microsoft.Bcl.AsyncInterfaces.
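
A minimal sketch of raising the pins, assuming an SDK-style `.csproj` that pins these packages directly with `PackageReference`. Only the packages your app already pins need to change.

```xml
<!-- Assumption: the app pins these packages directly in its project file. -->
<ItemGroup>
  <PackageReference Include="System.Text.Json" Version="10.0.16" />
  <PackageReference Include="System.Text.Encodings.Web" Version="10.0.16" />
  <PackageReference Include="System.IO.Pipelines" Version="10.0.16" />
</ItemGroup>

<!-- Applies only when targeting .NET Framework. -->
<ItemGroup Condition="'$(TargetFrameworkIdentifier)' == '.NETFramework'">
  <PackageReference Include="Microsoft.Bcl.AsyncInterfaces" Version="10.0.16" />
</ItemGroup>
```

With Central Package Management, the versions go in the `PackageVersion` items of `Directory.Packages.props` instead.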

## [1.0.6](https://github.com/anthropics/anthropic-sdk-csharp/compare/Vertex-v1.0.5...Vertex-v1.0.6) (2026-12-09)

### Performance Improvements

* **vertex:** allocate less memory for large image and PDF requests

  Request bodies no longer escape `+`, `<`, `>`, `&`, `'`, backticks or most non-ASCII text as `\uXXXX`. The JSON is semantically unchanged.
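
A small sketch of the difference, using System.Text.Json directly.

```csharp
using System;
using System.Text.Encodings.Web;
using System.Text.Json;

const string text = "a+b<c";

// The default encoder writes `+` and `<` as six-character escapes.
string escaped = JsonSerializer.Serialize(text);

// The relaxed encoder leaves `+` and `<` unescaped.
var relaxedOptions = new JsonSerializerOptions
{
    Encoder = JavaScriptEncoder.UnsafeRelaxedJsonEscaping,
};
string relaxed = JsonSerializer.Serialize(text, relaxedOptions);

Console.WriteLine(escaped); // "a\u002Bb\u003Cc"
Console.WriteLine(relaxed); // "a+b<c"

// Both forms parse back to the same string.
bool same = JsonSerializer.Deserialize<string>(escaped) == JsonSerializer.Deserialize<string>(relaxed);
Console.WriteLine(same); // True
```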

## [1.0.5](https://github.com/anthropics/anthropic-sdk-csharp/compare/Vertex-v1.0.4...Vertex-v1.0.5) (2026-12-07)

### Bug Fixes

* **deps:** require System.Text.Json 10.0.13

  An app that pins System.Text.Json below 10.0.13 gets build error NU1605 until it raises the pin.

## [1.0.4](https://github.com/anthropics/anthropic-sdk-csharp/compare/Vertex-v1.0.3...Vertex-v1.0.4) (2026-11-30)

### Bug Fixes

* **vertex:** reject Admin API requests with a clear error

## [1.0.3](https://github.com/anthropics/anthropic-sdk-csharp/compare/Vertex-v1.0.2...Vertex-v1.0.3) (2026-11-16)

### Bug Fixes

* **vertex:** request the `cloud-platform` scope for default credentials

## [1.0.2](https://github.com/anthropics/anthropic-sdk-csharp/compare/Vertex-v1.0.1...Vertex-v1.0.2) (2026-11-10)

### Bug Fixes

* **vertex:** percent-encode the project ID, region and model in the request path, so a value containing `/` can't send the request to a different path, and throw if the project ID or region is empty, `"."` or `".."`
* **vertex:** throw if the model is empty or starts with `;`, `.;` or `..;` (such as `"..;x"`), because a server that drops `;` and everything after it would read the value as an empty or dot segment
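
The rules above can be sketched as follows. The helper names (`EncodeProjectOrRegion`, `EncodeModel`), the `ArgumentException` type and the use of `Uri.EscapeDataString` are assumptions for illustration, not the SDK's actual code.

```csharp
using System;

// Hypothetical helper: validates and percent-encodes a project ID or region.
static string EncodeProjectOrRegion(string value, string name)
{
    // "." is left as-is by percent-encoding, so dot segments must be rejected explicitly.
    if (value is "" or "." or "..")
        throw new ArgumentException("Must not be empty or a dot segment.", name);

    return Uri.EscapeDataString(value);
}

// Hypothetical helper: validates and percent-encodes a model name.
static string EncodeModel(string model)
{
    // Dropping `;` and what follows would leave "", "." or ".." for these prefixes.
    if (model.Length == 0
        || model.StartsWith(";", StringComparison.Ordinal)
        || model.StartsWith(".;", StringComparison.Ordinal)
        || model.StartsWith("..;", StringComparison.Ordinal))
        throw new ArgumentException("Must not reduce to an empty or dot segment.", nameof(model));

    return Uri.EscapeDataString(model);
}

// The slash is encoded, so the value stays inside one path segment.
Console.WriteLine(EncodeProjectOrRegion("a/b", "projectId")); // a%2Fb
Console.WriteLine(EncodeModel("x/y")); // x%2Fy
```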

## [1.0.1](https://github.com/anthropics/anthropic-sdk-csharp/compare/Vertex-v1.0.0...Vertex-v1.0.1) (2026-10-26)

### Bug Fixes

* **vertex:** send the `Content-Type` header

## [1.0.0](https://github.com/anthropics/anthropic-sdk-csharp/compare/Vertex-v0.7.0...Vertex-v1.0.0) (2026-10-21)

### ⚠ BREAKING CHANGES

* **api:** add support for new API version 2026-10-21

### Features

* **api:** add support for new API version 2026-10-21

## [0.7.0](https://github.com/anthropics/anthropic-sdk-csharp/compare/Vertex-v0.6.0...Vertex-v0.7.0) (2026-10-20)

### Features

* **vertex:** throw `NotSupportedException` for `UserProfiles` requests on `AnthropicVertexClient`, which doesn't support them

## [0.6.0](https://github.com/anthropics/anthropic-sdk-csharp/compare/Vertex-v0.5.3...Vertex-v0.6.0) (2026-10-14)

### Features

* **client:** add native support for OpenTelemetry tracing

  To collect the SDK's spans, add the `com.anthropic.sdk.csharp*` source to your tracer provider. To disable tracing, initialize the client with `OpenTelemetry = false` or set `ANTHROPIC_OPEN_TELEMETRY=false`. Learn more in the [documentation](https://platform.claude.com/docs/en/manage-claude/opentelemetry/sdk).
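
A minimal sketch of registering that source, assuming the app references the `OpenTelemetry` and `OpenTelemetry.Exporter.Console` NuGet packages. The console exporter is only an example choice; any exporter can take its place.

```csharp
using OpenTelemetry;
using OpenTelemetry.Trace;

// Listen to every activity source whose name starts with the SDK's prefix.
using var tracerProvider = Sdk.CreateTracerProviderBuilder()
    .AddSource("com.anthropic.sdk.csharp*")
    .AddConsoleExporter() // Assumption: print spans to the console for a quick check.
    .Build();

// Create and use the client here, while the provider is still alive.
```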

## 0.5.3 (2026-08-19)

Full Changelog: [Vertex-v0.5.2...Vertex-v0.5.3](https://github.com/anthropics/anthropic-sdk-csharp/compare/Vertex-v0.5.2...Vertex-v0.5.3)

### Bug Fixes

* suppress env-resolved first-party credentials in Vertex, Aws, and Mantle clients ([#153](https://github.com/anthropics/anthropic-sdk-csharp/issues/153)) ([e955dfe](https://github.com/anthropics/anthropic-sdk-csharp/commit/e955dfef3cc11cdc03991c6b32ff497b24766550))
* **vertex:** use `VERTEX_ACCESS_TOKEN`, when set, instead of application default credentials ([#164](https://github.com/anthropics/anthropic-sdk-csharp/issues/164)) ([e8449d7](https://github.com/anthropics/anthropic-sdk-csharp/commit/e8449d78ddbc7f1bcb8069ec82418b22b8ab815b))

## 0.5.2 (2026-08-07)

Full Changelog: [Vertex-v0.5.1...Vertex-v0.5.2](https://github.com/anthropics/anthropic-sdk-csharp/compare/Vertex-v0.5.1...Vertex-v0.5.2)

### Bug Fixes

* **client:** preserve the URL port when adapting Bedrock and Vertex requests ([#137](https://github.com/anthropics/anthropic-sdk-csharp/issues/137)) ([6ef8819](https://github.com/anthropics/anthropic-sdk-csharp/commit/6ef881945d122f20c551c8875d49eefb40dc58f6))

## 0.5.1 (2026-06-24)

Full Changelog: [Vertex-v0.5.0...Vertex-v0.5.1](https://github.com/anthropics/anthropic-sdk-csharp/compare/Vertex-v0.5.0...Vertex-v0.5.1)

### Chores

* **internal:** add lock file ([#63](https://github.com/anthropics/anthropic-sdk-csharp/issues/63)) ([6a75efb](https://github.com/anthropics/anthropic-sdk-csharp/commit/6a75efbe17fc5741cd809bcb6d4ce4514eb0fd37))

## 0.5.0 (2026-06-09)

Full Changelog: [Vertex-v0.4.0...Vertex-v0.5.0](https://github.com/anthropics/anthropic-sdk-csharp/compare/Vertex-v0.4.0...Vertex-v0.5.0)

### Features

* **api:** add support for claude-mythos-5 and claude-fable-5, including server-side fallbacks on refusal ([a9d68ed](https://github.com/anthropics/anthropic-sdk-csharp/commit/a9d68ed7e6b023429943e8f9662a7d45bc407890))
* **client:** add client-side fallback middleware for API providers that do not support server-side fallbacks ([a9d68ed](https://github.com/anthropics/anthropic-sdk-csharp/commit/a9d68ed7e6b023429943e8f9662a7d45bc407890))

## 0.4.0 (2026-05-05)

Full Changelog: [Vertex-v0.3.2...Vertex-v0.4.0](https://github.com/anthropics/anthropic-sdk-csharp/compare/Vertex-v0.3.2...Vertex-v0.4.0)

### Features

* **client:** add Workload Identity Federation, interactive OAuth, and auth profiles ([#832](https://github.com/anthropics/anthropic-sdk-csharp/issues/832)) ([cb1a18b](https://github.com/anthropics/anthropic-sdk-csharp/commit/cb1a18bd44f44838dd558ee5e74c40800f977703))


### Bug Fixes

* **client:** adjust credentials auth to be consistent with other SDKs ([#829](https://github.com/anthropics/anthropic-sdk-csharp/issues/829)) ([7dd7106](https://github.com/anthropics/anthropic-sdk-csharp/commit/7dd7106d73553e5768513d9aa3e8b3b523b789ee))

## 0.3.2 (2026-04-16)

Full Changelog: [Vertex-v0.3.1...Vertex-v0.3.2](https://github.com/anthropics/anthropic-sdk-csharp/compare/Vertex-v0.3.1...Vertex-v0.3.2)

## 0.3.1 (2026-04-14)

Full Changelog: [Vertex-v0.3.0...Vertex-v0.3.1](https://github.com/anthropics/anthropic-sdk-csharp/compare/Vertex-v0.3.0...Vertex-v0.3.1)

## 0.3.0 (2026-04-10)

Full Changelog: [Vertex-v0.2.1...Vertex-v0.3.0](https://github.com/anthropics/anthropic-sdk-csharp/compare/Vertex-v0.2.1...Vertex-v0.3.0)

### Features

* **vertex:** add support for the EU region ([#798](https://github.com/anthropics/anthropic-sdk-csharp/issues/798)) ([761d0b2](https://github.com/anthropics/anthropic-sdk-csharp/commit/761d0b28ffd1e5c02edf815b0ae79250bf34a0b6))

## 0.2.1 (2026-04-07)

Full Changelog: [Vertex-v0.2.0...Vertex-v0.2.1](https://github.com/anthropics/anthropic-sdk-csharp/compare/Vertex-v0.2.0...Vertex-v0.2.1)

## 0.2.0 (2026-04-03)

Full Changelog: [Vertex-v0.1.0...Vertex-v0.2.0](https://github.com/anthropics/anthropic-sdk-csharp/compare/Vertex-v0.1.0...Vertex-v0.2.0)

### Features

* **vertex:** add support for US multi-region endpoint ([b1b7998](https://github.com/anthropics/anthropic-sdk-csharp/commit/b1b7998df74445f8ec4af7d60e817616ebaec686))

## 0.1.0 (2026-03-16)

Full Changelog: [Vertex-v0.0.1...Vertex-v0.1.0](https://github.com/anthropics/anthropic-sdk-csharp/compare/Vertex-v0.0.1...Vertex-v0.1.0)

### Features

* **tests:** update mock server ([775f7d1](https://github.com/anthropics/anthropic-sdk-csharp/commit/775f7d174fe5729675c7fe91d1c7bd9749e7c053))


### Bug Fixes

* **docs:** make XML comments valid ([#141](https://github.com/anthropics/anthropic-sdk-csharp/issues/141)) ([6251881](https://github.com/anthropics/anthropic-sdk-csharp/commit/62518812ab63e2ef7162e803167e821815160661))


### Chores

* **client:** update Microsoft.Bcl.Memory ([5fcec90](https://github.com/anthropics/anthropic-sdk-csharp/commit/5fcec90dffb11bb3f99ff5ecd919d193c8994abb))
* **docs:** add undocumented parameters to the README ([1d996bb](https://github.com/anthropics/anthropic-sdk-csharp/commit/1d996bb26dc18826832dc56ed44fb82669f1ee68))
* **docs:** minor example cleanup ([e14da75](https://github.com/anthropics/anthropic-sdk-csharp/commit/e14da75bf138420ed889c2fbc0b6f80956345e4d))

## 0.0.1 (2026-02-12)

Full Changelog: [...Vertex-v0.0.1](https://github.com/anthropics/anthropic-sdk-csharp/compare/...Vertex-v0.0.1)

### Features

* add Vertex provider ([#108](https://github.com/anthropics/anthropic-sdk-csharp/issues/108)) ([154b77b](https://github.com/anthropics/anthropic-sdk-csharp/commit/154b77beb7957e731e1ff0620bf913d632897c47))
